---
title: Project IDs for project tags
url: https://platform.claude.com/docs/en/manage-claude/project-tags/project-ids
description: Where to get claude.ai project IDs for the project tag endpoints, and how protected, upgraded, and archived projects behave.
featureMetadata:
  status: beta
  betaHeader: ce-project-tags-2026-10-09
---

This page lists the sources of project IDs for [project tags](https://platform.claude.com/docs/en/manage-claude/project-tags) and the kinds of project that need special handling.

## Sources of project IDs

<Warning>
  If you use the Compliance API, keep its `read:compliance_user_data` scope on a separate key, not on the one that sets project tags. A key with that scope can read every chat, file, and project in your organization.
</Warning>

To get a classic project’s ID, or many IDs at once, use one of these sources:

* **Export CSV** on the [spend by project or tag](https://claude.ai/admin-settings/usage/projects) page under **Organization settings** in claude.ai

  * **What you need:** A role that can view spend by project
  * **What it lists:** Classic projects and projects in the new projects experience that have spend in the period that you choose, up to the last 30 days
  * **Where the ID is:** The **Project ID** column when you group by project

* [Get Chat Project Usage](https://platform.claude.com/docs/en/api/beta/organization/analytics/apps/chat/projects/list) for classic projects and [`GET /v1/organizations/analytics/projects`](https://platform.claude.com/docs/en/manage-claude/analytics-api#how-metrics-are-defined) for the new projects experience, in the [Claude Enterprise Analytics API](https://platform.claude.com/docs/en/manage-claude/analytics-api#get-access-to-the-claude-enterprise-analytics-api)

  * **What you need:** The Analytics API turned on and the `read:analytics` scope
  * **What it lists:** Projects with activity (for classic projects, chat activity) in the period that you ask for
  * **Where the ID is:** `project_id`

* [List projects](https://platform.claude.com/docs/en/api/compliance/apps/projects/list) in the [Compliance API](https://platform.claude.com/docs/en/manage-claude/compliance-api)

  * **What you need:** The Compliance API turned on and the `read:compliance_user_data` scope
  * **What it lists:** Every project, including deleted classic projects and projects that nobody has used
  * **Where the ID is:** `id`
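
The two APIs put the ID in different fields. The following minimal sketch reads the right field for each one, assuming that you already fetched the records and parsed them into dictionaries. The `project_id` and `id` field names come from the list above. The source labels, the `collect_ids` helper, and the sample records are hypothetical.

```python
# Field that holds the project ID in each API's records.
# The labels "analytics" and "compliance" are hypothetical.
ID_FIELD = {
    "analytics": "project_id",
    "compliance": "id",
}


def collect_ids(source, records):
    """Hypothetical helper: return unique project IDs in first-seen order."""
    field = ID_FIELD[source]
    # dict.fromkeys drops duplicates and keeps insertion order.
    # Records with a missing or empty ID are skipped.
    return list(dict.fromkeys(r[field] for r in records if r.get(field)))


# Hypothetical records. Real IDs and responses look different.
analytics_records = [
    {"project_id": "example-id-a"},
    {"project_id": "example-id-a"},
    {"project_id": "example-id-b"},
]
compliance_records = [{"id": "example-id-a"}, {"id": "example-id-c"}]

print(collect_ids("analytics", analytics_records))  # ['example-id-a', 'example-id-b']
print(collect_ids("compliance", compliance_records))  # ['example-id-a', 'example-id-c']
```

The sketch removes duplicates in case a project appears more than once, for example when you combine the results of several periods.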

The CSV file shows **Private project** in place of the name of any project that isn’t open to your whole organization.
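
Several rows can therefore share that label, so the name doesn’t identify a project. The following minimal sketch keys the export by ID instead, assuming a file that is grouped by project. The **Project ID** column and the **Private project** label come from this page. `YOUR_NAME_COLUMN` is a placeholder for the header of the name column in your own export. The `read_projects` helper and the sample rows are hypothetical.

```python
import csv
import io

ID_COLUMN = "Project ID"
NAME_COLUMN = "YOUR_NAME_COLUMN"  # Placeholder: use the header in your export.
HIDDEN_NAME = "Private project"


def read_projects(csv_file):
    """Hypothetical helper: map each project ID to its name, or None if hidden."""
    projects = {}
    for row in csv.DictReader(csv_file):
        project_id = row[ID_COLUMN].strip()
        if not project_id:
            continue  # Skip rows that have no ID.
        name = row[NAME_COLUMN]
        projects[project_id] = None if name == HIDDEN_NAME else name
    return projects


# Hypothetical export contents. A real export can have other columns.
sample = io.StringIO(
    "YOUR_NAME_COLUMN,Project ID\n"
    "Onboarding,example-id-a\n"
    "Private project,example-id-b\n"
    "Private project,example-id-c\n"
)

projects = read_projects(sample)
print(projects)
# {'example-id-a': 'Onboarding', 'example-id-b': None, 'example-id-c': None}
```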

If you can’t get a classic project’s ID, someone who can edit the project can tag it in claude.ai instead.

## Which ID and Admin API key to use

These cases affect which ID and which Admin API key a request needs:

* **Projects in the new projects experience:** The `claude_project_id` field in the response holds the project’s `chan_` ID.
* **Archived projects:** An archived classic project might be one that was upgraded. See [Upgraded projects](https://platform.claude.com/docs/en/manage-claude/project-tags/project-ids#upgraded-projects).
* **Projects in linked organizations:** Each Claude organization linked under a parent organization needs its own Admin API key.
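
For linked organizations, one approach is to group projects by organization before you send any request, so that each batch uses the matching key. The following minimal sketch assumes that you already know which organization owns each project. The `batch_by_key` helper, the organization labels, the IDs, and the placeholder keys are all hypothetical.

```python
from collections import defaultdict


def batch_by_key(projects, admin_keys):
    """Hypothetical helper: pair each organization's Admin API key with its project IDs.

    projects: iterable of (organization, project_id) pairs
    admin_keys: mapping of organization to that organization's Admin API key
    """
    ids_by_org = defaultdict(list)
    for organization, project_id in projects:
        ids_by_org[organization].append(project_id)

    # Fail before any request is sent if an organization has no key of its own.
    missing = sorted(set(ids_by_org) - set(admin_keys))
    if missing:
        raise LookupError(f"No Admin API key for: {', '.join(missing)}")

    return [(admin_keys[org], ids) for org, ids in ids_by_org.items()]


# Hypothetical values. Load real keys from a secret store, not from source code.
admin_keys = {"org-east": "placeholder-key-east", "org-west": "placeholder-key-west"}
projects = [
    ("org-east", "example-id-a"),
    ("org-west", "example-id-b"),
    ("org-east", "example-id-c"),
]

batches = batch_by_key(projects, admin_keys)
```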

## Projects protected with trusted devices

A project in the new projects experience can be protected so that people can use it only on a device that they registered as trusted. Protection affects project tags in these ways:

* An Admin API key isn’t tied to a device, so requests for a protected project’s tags return the same `404` error as for a deleted project.
* The project keeps its tags.
* No API shows which projects are protected.
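
A `404` error alone therefore doesn’t tell you whether a project was deleted or is protected. The following minimal sketch keeps any tags that you stored earlier and sets the project aside for review. The `fetch_tags` callable is a hypothetical stand-in for your own request code, and the tag values are placeholders.

```python
def refresh_tags(project_ids, fetch_tags, cache):
    """Hypothetical helper: update cache and return the IDs that returned 404.

    fetch_tags(project_id) is your own code and returns (status_code, tags).
    """
    needs_review = []
    for project_id in project_ids:
        status, tags = fetch_tags(project_id)
        if 200 <= status < 300:  # Any HTTP success status.
            cache[project_id] = tags
        elif status == 404:
            # Deleted or protected: leave the cached tags untouched.
            needs_review.append(project_id)
        else:
            raise RuntimeError(f"Unexpected status {status} for {project_id}")
    return needs_review


# Hypothetical responses that stand in for real requests.
responses = {
    "example-id-a": (200, "placeholder-fetched-tags"),
    "example-id-b": (404, None),
}
cache = {"example-id-b": "placeholder-stored-tags"}

needs_review = refresh_tags(["example-id-a", "example-id-b"], responses.get, cache)
print(needs_review)  # ['example-id-b']
print(cache["example-id-b"])  # placeholder-stored-tags
```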

If **Require trusted devices** is on, a private project that someone creates on a trusted device can start out protected. The project stays protected even if your organization later turns the setting off. The setting is in the **Remote sessions** section of the [Capabilities](https://claude.ai/admin-settings/capabilities) page under **Organization settings** in claude.ai.

## Upgraded projects

An upgrade archives the classic project and creates an upgraded project in the new projects experience, with its own ID. This affects project tags in these ways:

* **Both IDs work:** You can use either ID with the project tag endpoints.
* **New work runs in the upgraded project:** To tag that work, use the upgraded project’s ID. A tag set with the classic ID after the upgrade stays on the classic project and doesn’t reach the upgraded project.
* **No field links the two IDs:** Copy the upgraded project’s ID from its claude.ai URL, where it appears after `/project/` and before any question mark, or see [Sources of project IDs](https://platform.claude.com/docs/en/manage-claude/project-tags/project-ids#sources-of-project-ids).
* **Tags normally carry over:** The upgraded project normally gets the classic project’s tags. Projects upgraded on or before November 30, 2026, might need their tags added again.
* **Older chats and sessions stay:** Usage from chats and sessions that started before the upgrade still counts under the classic project and its tags.
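
The following minimal sketch covers one of these steps: reading the upgraded project’s ID from its URL. The `/project/` rule comes from the list above. The helper and the sample URL are hypothetical.

```python
from urllib.parse import urlsplit


def project_id_from_url(url):
    """Hypothetical helper: return the path segment that follows /project/."""
    # urlsplit separates the query string, so .path stops before any "?".
    _, _, rest = urlsplit(url).path.partition("/project/")
    project_id = rest.split("/")[0]
    if not project_id:
        raise ValueError(f"No project ID in {url!r}")
    return project_id


# Hypothetical URL.
upgraded_id = project_id_from_url("https://claude.ai/project/example-id-a?example=1")

print(upgraded_id)  # example-id-a
```

Set any missing tags with the upgraded project’s ID, because a tag set with the classic ID stays on the classic project.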