---
title: Project tag rules and limits
url: https://platform.claude.com/docs/en/manage-claude/project-tags/rules-and-limits
description: The endpoints, limits, and rules of the Admin API for project tags, including archiving and report timing.
featureMetadata:
  status: beta
  betaHeader: ce-project-tags-2026-10-09
---

This page lists the rules and limits that apply when you manage [project tags](https://platform.claude.com/docs/en/manage-claude/project-tags) through the Admin API.

## Project tag endpoints

The API reference describes each endpoint’s parameters and response. All paths are relative to `https://api.anthropic.com/v1/organizations/apps`:

| Endpoint | Request |
| ----- | ----- |
| [List Project Tag Keys](https://platform.claude.com/docs/en/api/beta/organization/apps/project_tag_keys/list) | `GET /project_tag_keys` |
| [Get Project Tag Key](https://platform.claude.com/docs/en/api/beta/organization/apps/project_tag_keys/retrieve) | `GET /project_tag_keys/{project_tag_key_id}` |
| [List Project Tag Values](https://platform.claude.com/docs/en/api/beta/organization/apps/project_tag_keys/values/list) | `GET /project_tag_keys/{project_tag_key_id}/values` |
| [Add Project Tag Value](https://platform.claude.com/docs/en/api/beta/organization/apps/project_tag_keys/values/create) | `POST /project_tag_keys/{project_tag_key_id}/values` |
| [Get Project Tags](https://platform.claude.com/docs/en/api/beta/organization/apps/projects/tags/retrieve) | `GET /projects/{claude_project_id}/tags` |
| [Update Project Tags](https://platform.claude.com/docs/en/api/beta/organization/apps/projects/tags/update) | `POST /projects/{claude_project_id}/tags` |
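
The following minimal sketch shows one way to turn the table into a method and a full URL. The base URL, methods, and paths come from the table. The short endpoint names, the `build_request` helper, and the example ID are hypothetical. The sketch leaves out authentication, headers, and request bodies.

```python
from urllib.parse import quote

BASE_URL = "https://api.anthropic.com/v1/organizations/apps"

# The dictionary keys are hypothetical short names, not API identifiers.
ENDPOINTS = {
    "list_keys": ("GET", "/project_tag_keys"),
    "get_key": ("GET", "/project_tag_keys/{project_tag_key_id}"),
    "list_values": ("GET", "/project_tag_keys/{project_tag_key_id}/values"),
    "add_value": ("POST", "/project_tag_keys/{project_tag_key_id}/values"),
    "get_tags": ("GET", "/projects/{claude_project_id}/tags"),
    "update_tags": ("POST", "/projects/{claude_project_id}/tags"),
}


def build_request(name: str, **ids: str) -> tuple[str, str]:
    """Hypothetical helper: return the HTTP method and URL for an endpoint."""
    method, template = ENDPOINTS[name]
    # Percent-encode each ID so that it stays inside a single path segment.
    encoded = {param: quote(value, safe="") for param, value in ids.items()}
    return method, BASE_URL + template.format(**encoded)


# "example-project" is a made-up ID.
print(build_request("update_tags", claude_project_id="example-project"))
```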

## Limits

Project tags have these limits:

| Item | Limit |
| ----- | ----- |
| Active tag keys in an organization | 64 |
| Tags on a project after a request, including tags whose tag key is archived | 16 |
| Tag keys in one request to set tags, removals included | 64 |
| Active values on a tag key’s list | 250,000 |
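
Two of these limits apply to a single request, so you can check them before you send it. This sketch assumes that you already have the project’s current tags, archived tag keys included. The `apply_changes` helper and the tag names are hypothetical, and using `None` to mark a removal is a local convention of this example, not necessarily the request format.

```python
from typing import Optional

MAX_KEYS_PER_REQUEST = 64  # Removals count toward this limit.
MAX_TAGS_PER_PROJECT = 16  # Tags whose tag key is archived count too.


def apply_changes(
    current: dict[str, str], changes: dict[str, Optional[str]]
) -> dict[str, str]:
    """Hypothetical helper: return the tags after the request, or raise."""
    if len(changes) > MAX_KEYS_PER_REQUEST:
        raise ValueError(f"{len(changes)} tag keys in one request")

    result = dict(current)
    for key, value in changes.items():
        if value is None:  # Assumption: None marks a removal in this sketch.
            result.pop(key, None)
        else:
            result[key] = value

    # The limit applies to the tags that remain after the whole request.
    if len(result) > MAX_TAGS_PER_PROJECT:
        raise ValueError(f"{len(result)} tags on the project after the request")
    return result


# Made-up tag keys and values.
print(apply_changes({"team": "search"}, {"team": None, "region": "emea"}))
# → {'region': 'emea'}
```

Because the limit of 16 counts tags after the request, a project that already has 16 tags stays within it when one request removes a tag and adds another.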

## Rules for tag key names and values

These rules apply to the names and values that you send:

* **Exact match:** A name in `tags` must match a tag key’s `key` exactly, including case. The API compares values the same way. The same text in two Unicode forms counts as two values, such as `é` written as one character and as `e` followed by a combining accent.

* **Characters:** A value must meet these rules:

  * It has 1–256 characters and can contain spaces and commas.
  * It can’t start or end with whitespace, and it can’t start with `anthropic:` in any mix of uppercase and lowercase letters.
  * It can’t contain tabs, line breaks, other control characters, or invisible characters, such as zero-width spaces or the joiners inside combined emoji.
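
The character rules can be approximated in a client-side check. This sketch flags characters in the Unicode categories `Cc`, `Cf`, `Zl`, and `Zp`. The API’s own check might differ, so a value that passes here can still be refused. The `value_problems` helper is hypothetical.

```python
import unicodedata

# Cc covers tabs and newlines, Cf covers zero-width spaces and joiners,
# and Zl and Zp are the Unicode line and paragraph separators.
REFUSED_CATEGORIES = {"Cc", "Cf", "Zl", "Zp"}


def value_problems(value: str) -> list[str]:
    """Hypothetical helper: list the rules that a tag value breaks."""
    problems = []
    if not 1 <= len(value) <= 256:
        problems.append("length")
    if value != value.strip():
        problems.append("leading or trailing whitespace")
    if value.lower().startswith("anthropic:"):
        problems.append("reserved prefix")
    if any(unicodedata.category(ch) in REFUSED_CATEGORIES for ch in value):
        problems.append("control or invisible character")
    return problems


print(value_problems("Research, EMEA"))  # → []
print(value_problems("Anthropic:internal"))  # → ['reserved prefix']

# The same text in two Unicode forms compares as two different strings.
composed = unicodedata.normalize("NFC", "caf\u00e9")
decomposed = unicodedata.normalize("NFD", "caf\u00e9")
print(composed == decomposed)  # → False
```

Normalizing new values to one form, such as NFC, is one way to avoid look-alike duplicates. Send names and values that already exist exactly as the API returns them.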

## If a tag key or a value is archived

Archiving doesn’t change any project: projects keep the tags that they have, and the API still returns them. What you can still do depends on what’s archived:

* **A value that a project already has:** Sending it again changes nothing and always succeeds, even if the tag key or the value is archived.
* **An archived tag key:** You can remove its value from a project. You can’t give a project a new value for it or add values to its list.
* **An archived value:** You can’t set it on a project that doesn’t already have it.
* **A tag key that was switched to any value:** It keeps its list, but the API doesn’t return that list. The API still refuses the values that are archived on the list.
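
The archiving rules for setting and removing a tag can be sketched as one decision, checked in order. The `archiving_allows` helper and its parameters are hypothetical, and `None` stands for “no value” only in this example. The sketch covers archiving alone, not the other rules and limits.

```python
from collections.abc import Set
from typing import Optional


def archiving_allows(
    current: Optional[str],  # The project's value now, or None if it has none.
    new: Optional[str],  # The value to set, or None to remove it (assumption).
    key_archived: bool,
    archived_values: Set[str],
) -> bool:
    """Hypothetical helper: True if archiving doesn't block the change."""
    if new is None:
        return True  # Archiving doesn't block a removal.
    if new == current:
        return True  # Sending the current value again changes nothing.
    if key_archived:
        return False  # An archived tag key can't get a new value.
    return new not in archived_values


# Made-up values: the project keeps "old", but another project can't get it.
print(archiving_allows("old", "old", False, {"old"}))  # → True
print(archiving_allows(None, "old", False, {"old"}))  # → False
```

For a tag key that allows any value, the API doesn’t return the list, so your code might not know `archived_values`. In that case, handle the refusal when it comes instead of relying on this check.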

## When reports show a project tag

A change can take several hours to reach reports. Until it does, reports can show usage from after the change under the previous value or under no value. Reports usually correct this within 1 or 2 days.
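
If your code reads reports after it changes tags, one option is to treat the numbers as provisional for a while. This sketch assumes that you record the time of each change yourself, and it uses 2 days, the upper end of the usual range, which isn’t a guarantee. The `is_provisional` helper and the dates are hypothetical.

```python
from datetime import datetime, timedelta, timezone

# Assumption: wait for the upper end of the usual 1 or 2 days.
SETTLE_TIME = timedelta(days=2)


def is_provisional(tag_changed_at: datetime, now: datetime) -> bool:
    """Hypothetical helper: True while reports might still be corrected."""
    return now - tag_changed_at < SETTLE_TIME


changed_at = datetime(2030, 1, 1, tzinfo=timezone.utc)  # Made-up date.
print(is_provisional(changed_at, changed_at + timedelta(hours=6)))  # → True
print(is_provisional(changed_at, changed_at + timedelta(days=3)))  # → False
```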

## What an Admin API key can change

An Admin API key with the project tag scopes isn’t held to the limits that people have in claude.ai:

* **Projects that you can’t edit:** The Admin API key reads and sets tags on projects across its organization, private projects included, except [those that return a `404` error](https://platform.claude.com/docs/en/manage-claude/project-tags#which-projects-can-have-tags). In claude.ai, only people who can edit a project can set its tags.
* **Required tag keys:** The Admin API key can remove the value of a tag key that your organization requires on newly created projects. In claude.ai, people can change that value but not remove it. The API doesn’t say which tag keys are required.

An Admin API key with only `write:project_tags` still sees a project’s tags, because each request that sets or removes tags returns all of them.
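
Because the API doesn’t say which tag keys are required, code that removes tags can’t detect them on its own. A minimal sketch of a safeguard, assuming that you copy the required tag keys from claude.ai into your own configuration: `REQUIRED_TAG_KEYS`, `blocked_removals`, and the tag key names are hypothetical.

```python
from collections.abc import Iterable

# Assumption: you maintain this set by hand. "cost_center" is a made-up name.
REQUIRED_TAG_KEYS = frozenset({"cost_center"})


def blocked_removals(keys_to_remove: Iterable[str]) -> list[str]:
    """Hypothetical helper: list the removals that target a required tag key."""
    # Set intersection is case-sensitive, like the API's name matching.
    return sorted(REQUIRED_TAG_KEYS.intersection(keys_to_remove))


print(blocked_removals(["team", "cost_center"]))  # → ['cost_center']
```

An owner can change which tag keys are required, so the set can go out of date.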

## What stays in claude.ai

The Admin API can’t create tag keys or projects. It also can’t do the following tasks, which an organization owner does from the [tags page](https://claude.ai/admin-settings/tags) in claude.ai:

* Archive or restore a tag key
* Archive or restore a value on a tag key’s list
* Switch a tag key between **Predefined values only** and **Any value**
* Make a tag key required on newly created projects
* Allow a tag key on chats and sessions or require it on new ones

## Rate limits

These endpoints count toward your organization’s [Admin API rate limit](https://platform.claude.com/docs/en/manage-claude/user-management#rate-limits). Each request names one project or adds one value, so a bulk job needs one request for each project or value. Allow for the rate limit when you plan the job.

To learn which failed requests to send again, see [A request returns a `429` or `503` error](https://platform.claude.com/docs/en/manage-claude/project-tags/troubleshooting#retryable-errors). If a request fails for a project created moments ago, see [A request for one project or tag key returns a `404` error](https://platform.claude.com/docs/en/manage-claude/project-tags/troubleshooting#one-request-returns-404).
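
The following sketch shows one way to pace a bulk job that sets tags, with exponential backoff on `429` and `503` errors. The `run_bulk` helper and the `send` callable are hypothetical: `send` stands for your own code that sends one request and returns its HTTP status. The pause, the number of attempts, and the backoff strategy are assumptions to adjust to your rate limit.

```python
import time
from collections.abc import Callable, Iterable

RETRYABLE_STATUSES = {429, 503}


def run_bulk(
    project_ids: Iterable[str],
    send: Callable[[str], int],  # Hypothetical: sends one request.
    pause: float = 1.0,  # Assumption: seconds to wait after each project.
    max_attempts: int = 5,  # Assumption: attempts per project, at least 1.
    sleep: Callable[[float], None] = time.sleep,
) -> dict[str, int]:
    """Hypothetical helper: return the last HTTP status for each project."""
    results = {}
    for project_id in project_ids:
        for attempt in range(max_attempts):
            status = send(project_id)
            if status not in RETRYABLE_STATUSES or attempt == max_attempts - 1:
                break
            sleep(pause * 2**attempt)  # Double the wait after each failure.
        results[project_id] = status
        sleep(pause)  # Spread the requests out over time.
    return results


# A stand-in for real requests: one 429 error, then two successes.
statuses = iter([429, 200, 200])
print(run_bulk(["a", "b"], lambda _: next(statuses), pause=0.01))
# → {'a': 200, 'b': 200}
```

Repeating a request that sets tags fits this pattern because sending a value that a project already has changes nothing.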

## Activity Feed activities

Each request that changes something adds one activity to your organization’s [Compliance API Activity Feed](https://platform.claude.com/docs/en/manage-claude/compliance-activity-feed). Its `type` is `claude_project_tag_key_values_updated` when you add a value and `claude_project_tags_updated` when you set or remove tags. For their fields, see [Query compliance activities](https://platform.claude.com/docs/en/api/compliance/activities/list).

If a request makes the change but returns a `503` error, the Activity Feed might have no activity for it.
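
To pick out project tag changes from the feed, you can filter on `type`. This sketch assumes that you already fetched the activities and parsed each one into a dictionary. The two project tag `type` values come from this page, while `count_tag_activities` and the sample activities are hypothetical.

```python
from collections import Counter
from collections.abc import Iterable

TAG_ACTIVITY_TYPES = {
    "claude_project_tag_key_values_updated",  # A value was added.
    "claude_project_tags_updated",  # Tags were set or removed.
}


def count_tag_activities(activities: Iterable[dict]) -> Counter:
    """Hypothetical helper: count the project tag activities by type."""
    return Counter(
        activity["type"]
        for activity in activities
        if activity["type"] in TAG_ACTIVITY_TYPES
    )


# Made-up activities that show only the type field.
sample = [
    {"type": "claude_project_tags_updated"},
    {"type": "example_other_activity"},
    {"type": "claude_project_tags_updated"},
]
print(count_tag_activities(sample)["claude_project_tags_updated"])  # → 2
```

A missing activity doesn’t prove that nothing changed. To confirm a project’s tags after a `503` error, read them with Get Project Tags.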

## Rules for code that calls these endpoints

Follow these rules in code that calls the project tag endpoints:

* List your tag keys at the start of a run. If that request returns a `404` error, stop the run (see [Every request returns a `404` error](https://platform.claude.com/docs/en/manage-claude/project-tags/troubleshooting#every-request-returns-404)).
* Don’t store `allow_any_value` between runs. An owner can switch it at any time.
* Treat a project ID as an opaque string, and send it unchanged.
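
The first two rules can be sketched as a step at the start of each run. The `start_run` helper, the `RunStopped` exception, and the `list_tag_keys` callable are hypothetical: `list_tag_keys` stands for your own code that calls List Project Tag Keys and returns the HTTP status with every tag key. The sketch assumes that each tag key is a dictionary with `key` and `allow_any_value` fields.

```python
from collections.abc import Callable


class RunStopped(Exception):
    """Hypothetical exception: the run can't continue."""


def start_run(
    list_tag_keys: Callable[[], tuple[int, list[dict]]],  # Hypothetical.
) -> dict[str, bool]:
    """Hypothetical helper: map each tag key's name to allow_any_value."""
    status, tag_keys = list_tag_keys()
    if status == 404:
        raise RunStopped("Listing tag keys returned 404")
    if status != 200:  # Assumption: also stop on any other failure.
        raise RunStopped(f"Listing tag keys returned {status}")
    # Keep this mapping in memory for this run only. Don't save it.
    return {tag_key["key"]: tag_key["allow_any_value"] for tag_key in tag_keys}


# A stand-in response with a made-up tag key.
print(start_run(lambda: (200, [{"key": "team", "allow_any_value": False}])))
# → {'team': False}
```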