---
title: Project tags troubleshooting
url: https://platform.claude.com/docs/en/manage-claude/project-tags/troubleshooting
description: Fix errors from the Admin API for project tags, and find out why a report shows usage under an unexpected value.
featureMetadata:
  status: beta
  betaHeader: ce-project-tags-2026-10-09
---

This page lists the errors that the Admin API returns for [project tags](https://platform.claude.com/docs/en/manage-claude/project-tags) and the unexpected results that you might see in reports, with what to check for each.

## Every request returns a `404` error

[List your tag keys](https://platform.claude.com/docs/en/manage-claude/project-tags#list-your-tag-keys) with the same Admin API key and headers as the failing request. If that call also returns a `404` error, the endpoints aren’t available to the request. Check these causes:

* **The beta header is missing:** Send it with every request. See [Before you begin](https://platform.claude.com/docs/en/manage-claude/project-tags#before-you-begin).
* **The Admin API key is for a parent organization:** Use one from the organization that holds the projects.
* **Your organization doesn’t have access:** See [Project tags availability](https://platform.claude.com/docs/en/manage-claude/project-tags#availability).
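
The check above can be sketched as a small diagnostic. This is a minimal sketch: `list_tag_keys` is a hypothetical function that you supply to list your tag keys and return the HTTP status, and it assumes that beta names travel in a comma-separated `anthropic-beta` header. Confirm the header name in the setup instructions.

```python
from typing import Callable, Dict, List

# The beta name for project tags.
BETA_NAME = "ce-project-tags-2026-10-09"


def has_beta_header(headers: Dict[str, str]) -> bool:
    """Return True if the headers include the project tags beta name."""
    for name, value in headers.items():
        # Assumption: beta names are sent comma-separated in `anthropic-beta`.
        if name.lower() == "anthropic-beta":
            if BETA_NAME in (part.strip() for part in value.split(",")):
                return True
    return False


def causes_of_404(
    list_tag_keys: Callable[[Dict[str, str]], int],  # Hypothetical helper.
    headers: Dict[str, str],
) -> List[str]:
    """Return the causes left to check if listing tag keys returns 404."""
    if list_tag_keys(headers) != 404:
        # Listing didn't return 404, so these causes don't apply.
        return []
    if not has_beta_header(headers):
        # The headers alone show this cause, so fix it first.
        return ["The beta header is missing"]
    # These two causes can't be told apart from the headers.
    return [
        "The Admin API key is for a parent organization",
        "Your organization doesn't have access",
    ]
```

The sketch checks the header first because it’s the only cause that the request itself reveals.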

## A request for one project or tag key returns a `404` error

The API can’t find that tag key or project, so check the ID. See [Which projects can have tags](https://platform.claude.com/docs/en/manage-claude/project-tags#which-projects-can-have-tags).

For a project created moments ago, a request can return a `404` error for a short time, so send it again yourself. The SDK doesn’t retry this error. Don’t retry any other `404` error for a project.
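
One way to retry a request for a new project is a short, bounded loop. This is a minimal sketch: `send` is a hypothetical function that sends your request and returns the HTTP status, and the retry count and exponential backoff delays are illustrative assumptions, not documented values.

```python
import time
from typing import Callable


def send_for_new_project(
    send: Callable[[], int],  # Hypothetical helper: returns the HTTP status.
    max_retries: int = 4,  # Assumption: tune for your workload.
    first_delay: float = 1.0,  # Assumption: seconds before the first retry.
    sleep: Callable[[float], None] = time.sleep,
) -> int:
    """Retry 404 errors. Use only for a project created moments ago."""
    status = send()
    for retry in range(max_retries):
        if status != 404:
            break
        # Double the wait each time: 1, 2, 4, 8 seconds with the defaults.
        sleep(first_delay * 2**retry)
        status = send()
    return status
```

The cap on retries matters: if the `404` error remains after the last attempt, check the ID instead of retrying further.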

## A request returns a `400` or `403` error with an error code

Errors have the [standard error shape](https://platform.claude.com/docs/en/api/errors#error-shapes). Many `400` and `403` errors say what went wrong in `error.details.error_code`:

```json
{
  "type": "error",
  "error": {
    "type": "invalid_request_error",
    "message": "tags: every key must name a tag key defined in claude.ai's settings",
    "details": {
      "error_code": "unknown_tag_key"
    }
  },
  "request_id": "req_018EeWyXxfu5pfWkrYcMdjWG"
}
```

These are the `error_code` values that you’re most likely to get:

| `error_code` | Status | Meaning and what to do |
| ----- | ----- | ----- |
| `unknown_tag_key` | `400` | A name in `tags` isn’t one of your organization’s tag keys. [List your tag keys](https://platform.claude.com/docs/en/manage-claude/project-tags#list-your-tag-keys), and match `key` exactly. |
| `invalid_tag_value` | `400` | A value breaks one of the [rules for values](https://platform.claude.com/docs/en/manage-claude/project-tags/rules-and-limits#rules-for-tag-key-names-and-values). Send a value that follows them. |
| `tag_value_not_on_list` | `400` | The tag key takes only values on its list, and this value isn’t active there. Add it, or if it’s archived, have an owner restore it. |
| `tag_value_archived` | `400` | The tag key takes any value, but this value is archived on the list that the tag key keeps. Use another value. |
| `tag_key_archived` | `400` | The tag key is archived. See [If a tag key or a value is archived](https://platform.claude.com/docs/en/manage-claude/project-tags/rules-and-limits#if-a-tag-key-or-a-value-is-archived). |
| `tag_key_not_list` | `400` | The tag key takes any value, so you can’t list its values or add to them. Set the value on a project directly, without adding it first. |
| `too_many_listed_tag_values` | `400` | The list is at its [limit on active values](https://platform.claude.com/docs/en/manage-claude/project-tags/rules-and-limits#limits). An owner can archive values in claude.ai. |
| `ip_not_in_allowed_range` | `403` | The request came from outside your organization’s [IP allowlist](https://platform.claude.com/docs/en/manage-claude/ip-allowlist#claude-enterprise). Send it from an allowed address. |

These errors don’t say which tag caused them. To find out, send the tags one at a time. Each request that the API accepts takes effect, so the project can end up with only some of the tags.
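
Sending the tags one at a time can be sketched as a loop. This is a minimal sketch: `set_tags` is a hypothetical function that sets tags on one project and returns the HTTP status and the parsed JSON body. It assumes that the tags are a mapping from tag key to value, and that a request with one tag leaves the project’s other tags in place.

```python
from typing import Any, Callable, Dict, Optional, Tuple

# Hypothetical helper type: takes tags, returns (status, parsed JSON body).
SetTags = Callable[[Dict[str, str]], Tuple[int, Dict[str, Any]]]


def find_rejected_tags(
    set_tags: SetTags, tags: Dict[str, str]
) -> Dict[str, Optional[str]]:
    """Send each tag alone and map each rejected key to its error_code."""
    rejected: Dict[str, Optional[str]] = {}
    for key, value in tags.items():
        # An accepted request takes effect on the project.
        # Assumption: it leaves the project's other tags in place.
        status, body = set_tags({key: value})
        if status == 400:
            details = body.get("error", {}).get("details") or {}
            # None means that the error had no error_code.
            rejected[key] = details.get("error_code")
        elif status >= 300:
            # Other failures don't point to this tag, so stop here.
            raise RuntimeError(f"Unexpected status {status} for tag {key!r}")
    return rejected
```

Every key missing from the result was accepted and is now set on the project, so fix and resend only the rejected tags.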

## A request returns a `400` or `403` error with no error code

Most other errors, including `404` errors, have no `details` object. For a `400` or `403` error, check these causes:

* **`400`:** The body or a query parameter is malformed, or the request exceeds a [limit](https://platform.claude.com/docs/en/manage-claude/project-tags/rules-and-limits#limits) on tag keys in a request or on tags on a project. An ID that lacks a prefix the endpoint expects, such as the ID in a classic project’s URL, also returns a `400` error.
* **`403`:** The Admin API key lacks the scope that the request needs.
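
Because `details` can be absent, error handling needs to read it defensively. This minimal sketch returns the `error_code` when there is one and otherwise falls back on the status. The name `summarize_error` and the wording of the hints are illustrative, and it assumes that the body is JSON in the standard error shape.

```python
import json

# Illustrative hints for errors that have no error_code.
HINTS = {
    400: "Check the body, query parameters, limits, and ID prefix",
    403: "Check the scope of the Admin API key",
}


def summarize_error(status: int, raw_body: str) -> str:
    """Hypothetical helper: return the error_code, or a fallback summary."""
    # Assumption: the body is JSON in the standard error shape.
    error = json.loads(raw_body).get("error", {})
    # `details` can be absent, so default to an empty dict.
    code = (error.get("details") or {}).get("error_code")
    if code:
        return code
    # With no code, use a hint for the status, then the error's message.
    return HINTS.get(status, error.get("message", "Unknown error"))
```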

## A request returns a `429` or `503` error

Retry these errors as follows:

* **`429` errors:** Wait for the number of seconds in the `retry-after` header, then send the request again.
* **`503` errors:** Send the request again. After a `503` error on a `POST` request, the change might already be in place, but repeating the request gives the same result.
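
Both rules can be sketched as one retry loop. This is a minimal sketch: `send` is a hypothetical function that returns the HTTP status and response headers, and the retry count and fallback delay are illustrative assumptions.

```python
import time
from typing import Callable, Dict, Tuple


def send_with_retries(
    send: Callable[[], Tuple[int, Dict[str, str]]],  # Hypothetical helper.
    max_retries: int = 3,  # Assumption: tune for your workload.
    fallback_delay: float = 1.0,  # Assumption: seconds, not a documented value.
    sleep: Callable[[float], None] = time.sleep,
) -> int:
    """Retry 429 and 503 errors and return the last HTTP status."""
    status, headers = send()
    for _ in range(max_retries):
        if status == 429:
            # Header names are case-insensitive, so normalize them first.
            lowered = {name.lower(): value for name, value in headers.items()}
            # Wait for the number of seconds in `retry-after`, if present.
            sleep(float(lowered.get("retry-after", fallback_delay)))
        elif status == 503:
            # A repeated POST gives the same result, so resending is safe.
            sleep(fallback_delay)
        else:
            break
        status, headers = send()
    return status
```

Any other status ends the loop, because resending a `400` or `403` request unchanged doesn’t fix its cause.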

## A report shows the previous value or no value

If you changed the project tag recently, check the report again later. See [When reports show a project tag](https://platform.claude.com/docs/en/manage-claude/project-tags/rules-and-limits#when-reports-show-a-tag). Otherwise, check these causes:

* **The usage came before the tag:** See [Set a project’s tags](https://platform.claude.com/docs/en/manage-claude/project-tags#set-a-projects-tags).
* **The usage has no project:** See [Project tags considerations](https://platform.claude.com/docs/en/manage-claude/project-tags#considerations).
* **The project was upgraded:** See [Upgraded projects](https://platform.claude.com/docs/en/manage-claude/project-tags/project-ids#upgraded-projects).
